<!-- Copyright 2026 Anthropic PBC -->
<!-- SPDX-License-Identifier: Apache-2.0 -->

# Building blocks: a code-along

Workshop materials. Not maintained and not accepting contributions.

Six short programs, one per Claude Developer Platform feature, in the order we cover them in the session. Each one is a single
Python file against the plain Messages API. There's no framework and nothing to set up beyond the SDK.

The rhythm is the same every time:

1. Run the file.
2. Read what it printed, using "Watch for" below.
3. Change the one line marked `CHANGE ME` near the top.
4. Run it again.

All six share a story so the prompts aren't toys. Sutro is a made-up robotaxi company in San Francisco, and on a Saturday night
fourteen of its cars stop in-lane at Fell & Masonic just before a festival lets out. You don't need the story to use the code. Swap
in your own data and the code keeps the same shape.

## Setup (once)

```bash
git clone https://github.com/anthropics/cwc-workshops
cd cwc-workshops/building-blocks
python3 -m venv .venv && source .venv/bin/activate
pip install -r requirements.txt
export ANTHROPIC_API_KEY="<your workshop key>"  # replace the placeholder, keep the quotes
python check.py
```

You need Python 3.10 or newer. `check.py` should print three lines starting with `ok`, and if something is wrong it tells you what
to do. Falling behind is fine: every step stands alone, so skip to the next file whenever you like.

## 1. Code execution + Files API

```bash
python 01_code_execution.py
```

Uploads a week of stop events as a CSV, mounts it in Anthropic's sandbox, and asks a question in English. Claude writes the
analysis, Anthropic runs it, and you get the output and a short answer. The file never passes through the prompt.
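
A minimal sketch of what such a request can look like, built as a plain dict so it runs offline. It is not the contents of
`01_code_execution.py`. The `build_request` helper, the file id, the model, and `max_tokens` are made up for illustration, and the
tool version and the `container_upload` block are assumptions to check against the docs.

```python
import json


def build_request(file_id: str, question: str) -> dict:
    """Hypothetical helper: request fields that point at an uploaded file by id."""
    return {
        "model": "claude-sonnet-5-5",  # assumption: any model that supports code execution
        "max_tokens": 4096,  # assumption
        "betas": ["files-api-2025-04-14"],
        # Assumption: tool version string, check the docs for the current one.
        "tools": [{"type": "code_execution_20260120", "name": "code_execution"}],
        "messages": [
            {
                "role": "user",
                "content": [
                    {"type": "text", "text": question},
                    # Only the id travels in the prompt, not the CSV rows.
                    {"type": "container_upload", "file_id": file_id},
                ],
            }
        ],
    }


# "file_example" is a placeholder for the id the Files API returns after an upload.
request = build_request("file_example", "Which intersection had the most stops?")
print(json.dumps(request, indent=2))
```

The request stays the same size whether the CSV has a hundred rows or a million, because it carries an id rather than the data.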

**Watch for:** the code Claude wrote (`>>>`), then what it printed, then the `container` id on the last line.

**Change:** `QUESTION`. Ask something else about the same file.

Code execution is generally available. The Files API is in beta (`files-api-2025-04-14`).
[Docs](https://platform.claude.com/docs/en/agents-and-tools/tool-use/code-execution-tool)

## 2. Programmatic tool calling

```bash
python 02_programmatic_tools.py
```

One of *your* tools lists the code execution tool in `allowed_callers`, so instead of forty trips through the model, Claude writes
one piece of Python that calls `vehicle_route_get` forty times from the sandbox. The calls still reach your process as ordinary
`tool_use` blocks, many
at once. Only what the script prints goes back to the model.
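
Your side has two jobs: declare who may call the tool, and answer a batch of `tool_use` blocks. A minimal offline sketch, not the
workshop file: the `vehicle_id` parameter, the stub lookup, the helper names, and the fake batch are hypothetical.

```python
import json


def route_tool(from_code: bool) -> dict:
    """Hypothetical tool definition. `from_code` mirrors the FROM_CODE switch."""
    return {
        "name": "vehicle_route_get",
        "description": "Return the planned route for one vehicle.",
        "input_schema": {
            "type": "object",
            "properties": {"vehicle_id": {"type": "string"}},  # hypothetical parameter
            "required": ["vehicle_id"],
        },
        "allowed_callers": ["code_execution_20260120"] if from_code else ["direct"],
    }


def vehicle_route_get(vehicle_id: str) -> dict:
    """Stub standing in for your real lookup."""
    return {"vehicle_id": vehicle_id, "route": []}


def answer_tool_calls(content: list[dict]) -> dict:
    """One user message holding one tool_result per tool_use block."""
    results = [
        {
            "type": "tool_result",
            "tool_use_id": block["id"],
            "content": json.dumps(vehicle_route_get(**block["input"])),
        }
        for block in content
        if block["type"] == "tool_use"
    ]
    return {"role": "user", "content": results}


# A fake batch of forty calls, standing in for a real response.
batch = [
    {"type": "tool_use", "id": f"call_{i}", "name": "vehicle_route_get", "input": {"vehicle_id": f"car-{i}"}}
    for i in range(40)
]
reply = answer_tool_calls(batch)
print(len(reply["content"]))  # 40
```

`answer_tool_calls` doesn't care who made the call.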

**Watch for:** the code it wrote, and the tool-call and request counts on the last line.

**Change:** set `FROM_CODE = False`. Same answer, but now all forty results land in the context. Compare the last line of the two
runs.

Generally available. It needs a code execution tool of version `20260120` or later in the same request.
[Docs](https://platform.claude.com/docs/en/agents-and-tools/tool-use/programmatic-tool-calling)

## 3. Tool search

```bash
python 03_tool_search.py
```

Sixty admin tools, every one marked `defer_loading: True`, plus the tool search tool. Claude starts with none of the sixty in its
context. It searches your catalog, the matching definitions load, and it calls the right one.
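
A minimal offline sketch of that `tools` list. The service and action names are hypothetical, the search tool's `type` and `name`
are assumptions to check against the docs, and the `re` match at the end is a local stand-in for the search, which really runs on
Anthropic's side.

```python
import re

# Hypothetical catalog: 6 services x 10 actions = 60 tools.
SERVICES = ["fleet", "billing", "rider", "depot", "maps", "alerts"]
ACTIONS = ["get", "list", "create", "update", "delete", "pause", "resume", "export", "audit", "assign"]

catalog = [
    {
        "name": f"{service}_{action}",
        "description": f"{action.capitalize()} a {service} record.",
        "input_schema": {"type": "object", "properties": {}},
        "defer_loading": True,  # sent with the request, kept out of the context until found
    }
    for service in SERVICES
    for action in ACTIONS
]

# Assumption: the regex variant of the tool search tool. It is not deferred.
search_tool = {"type": "tool_search_tool_regex_20251119", "name": "tool_search_tool_regex"}
tools = [search_tool, *catalog]

upfront = [tool["name"] for tool in tools if not tool.get("defer_loading")]
print(upfront)  # ['tool_search_tool_regex']

# Local stand-in for a search: match a pattern against tool names only.
hits = [tool["name"] for tool in catalog if re.search(r"fleet_(pause|resume)", tool["name"])]
print(hits)  # ['fleet_pause', 'fleet_resume']
```

Consistent names and clear descriptions matter more here than usual, since they are what the search has to match.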

**Watch for:** `search →` (Claude querying your catalog), `loaded →` (the only definitions that entered the context), `call →`, and
the token comparison on the last line.

**Change:** `TASK`. Ask for something that needs two different services and watch what it loads.

Generally available, for catalogs up to 10,000 tools.
[Docs](https://platform.claude.com/docs/en/agents-and-tools/tool-use/tool-search-tool)

## 4. Advisor tool

```bash
python 04_advisor.py
```

Haiku 5.5 is the executor, the model on the request. It has one server tool, `advisor`, backed by Opus 5.5. At the judgment call it
consults Opus mid-turn, in the same request, then writes the plan itself.

**Watch for:** the advice comes back as `advisor_redacted_result`. On the 5.5 models it's encrypted: only the executor can read it, and
your code passes the block back unchanged. The last lines show what each model billed.
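
Passing the block back unchanged comes down to appending the assistant content as received. A minimal offline sketch:
`next_turn` and the fake response are hypothetical.

```python
EXECUTOR = "claude-haiku-5-5"

request = {
    "model": EXECUTOR,
    "max_tokens": 4096,
    "betas": ["advisor-tool-2026-03-01"],
    "tools": [{"type": "advisor_20260301", "name": "advisor", "model": "claude-opus-5-5"}],
    "messages": [{"role": "user", "content": "Fourteen cars are stopped at Fell & Masonic. Write the plan."}],
}


def next_turn(messages: list[dict], assistant_content: list[dict], user_text: str) -> list[dict]:
    """Hypothetical helper: keep every assistant block as-is, then add the follow-up."""
    return [
        *messages,
        {"role": "assistant", "content": assistant_content},
        {"role": "user", "content": user_text},
    ]


# Fake response content.
content = [
    {"type": "server_tool_use", "id": "srvtoolu_abc123", "name": "advisor", "input": {}},
    {
        "type": "advisor_tool_result",
        "tool_use_id": "srvtoolu_abc123",
        "content": {"type": "advisor_redacted_result", "encrypted_content": "opaque"},
    },
    {"type": "text", "text": "Plan goes here."},
]
messages = next_turn(request["messages"], content, "What changes if the festival runs late?")
print([message["role"] for message in messages])  # ['user', 'assistant', 'user']
```

Keeping only the `text` blocks would drop the advice from the next turn, so keep the whole list.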

**Change:** `EXECUTOR`. Try `claude-sonnet-5-5`. The executor can't be a more capable model than the advisor.

In beta (`advisor-tool-2026-03-01`).
[Docs](https://platform.claude.com/docs/en/agents-and-tools/tool-use/advisor-tool)

## 5. Effort

```bash
python 05_effort.py
```

One prompt with five planted mistakes, one model, run at `low` effort and again at `high`. Effort is the dial to reach for before you reach
for a different model.
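
A minimal offline sketch of why the comparison is fair: the two requests differ in one field. It assumes effort is set through
`output_config`; the `build_request` helper, the prompt, the model, and `max_tokens` are placeholders.

```python
LEVELS = ("low", "high")
PROMPT = "Find the mistakes in this incident report: ..."  # placeholder prompt


def build_request(prompt: str, effort: str) -> dict:
    """Hypothetical helper: same model and prompt, effort as the only variable."""
    return {
        "model": "claude-sonnet-5-5",  # assumption: any model that supports effort
        "max_tokens": 4096,  # assumption
        "output_config": {"effort": effort},  # assumption: check the docs for the field name
        "messages": [{"role": "user", "content": prompt}],
    }


first, second = (build_request(PROMPT, level) for level in LEVELS)

# List the top-level fields whose values differ between the two requests.
changed = [key for key in first if first[key] != second[key]]
print(changed)  # ['output_config']
```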

**Watch for:** the seconds and output tokens on each header line, and whether `low` missed anything on your run.

**Change:** `LEVELS`. Try `("medium", "xhigh")`.

Generally available. The comment at the bottom of the file shows task budgets, the same idea for a whole agent loop (beta,
`task-budgets-2026-03-13`).
[Docs](https://platform.claude.com/docs/en/build-with-claude/effort)

## 6. Memory tool + context editing

```bash
python 06_memory.py
```

The memory tool is client-side: Claude asks to `view` and `create` files under `/memories`, and your code decides where those land.
Session 1 is the Saturday debrief. Session 2 is a week later in a brand-new conversation, and it reads what session 1 wrote. The same
request turns on context editing, which drops old tool results server-side once a conversation gets long.
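
A minimal sketch of the client side, covering only `view` and `create`. It is not the handler in `06_memory.py`. The helper names,
return strings, and note text are hypothetical; the `command`, `path`, and `file_text` fields and the two version strings in
`REQUEST_FIELDS` are assumptions to check against the docs.

```python
import tempfile
from pathlib import Path

# Assumption: version strings for the memory tool and for clearing old tool results.
REQUEST_FIELDS = {
    "betas": ["context-management-2025-06-27"],
    "tools": [{"type": "memory_20250818", "name": "memory"}],
    "context_management": {"edits": [{"type": "clear_tool_uses_20250919"}]},
}
PREFIX = "/memories"


def to_local(root: Path, path: str) -> Path:
    """Map a /memories path to a file under root, rejecting anything that escapes it."""
    if path != PREFIX and not path.startswith(PREFIX + "/"):
        raise ValueError(f"not under {PREFIX}: {path}")
    root = root.resolve()
    target = (root / path[len(PREFIX):].lstrip("/")).resolve()
    if not target.is_relative_to(root):
        raise ValueError(f"path escapes {PREFIX}: {path}")
    return target


def handle(root: Path, tool_input: dict) -> str:
    """Hypothetical handler: run one memory command and return the tool_result text."""
    target = to_local(root, tool_input["path"])
    if tool_input["command"] == "create":
        target.parent.mkdir(parents=True, exist_ok=True)
        target.write_text(tool_input["file_text"], encoding="utf-8")
        return f"created {tool_input['path']}"
    if tool_input["command"] == "view":
        if target.is_dir():
            return "\n".join(sorted(child.name for child in target.iterdir()))
        return target.read_text(encoding="utf-8")
    raise ValueError(f"unsupported command: {tool_input['command']}")


with tempfile.TemporaryDirectory() as tmp:
    # Session 1 writes a note, session 2 reads it back from disk.
    handle(Path(tmp), {"command": "create", "path": "/memories/saturday.md", "file_text": "14 cars stopped"})
    print(handle(Path(tmp), {"command": "view", "path": "/memories/saturday.md"}))  # 14 cars stopped
```

The path check is there because the paths come from the model: without it, `/memories/../x` would write outside your directory.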

**Watch for:** the `memory.` lines in session 2, then look in `./sutro_memories/`. The API kept none of it.

**Change:** `NEXT_WEEK`. Ask what it remembers from last Saturday.

The memory tool is generally available. Context editing is in beta (`context-management-2025-06-27`).
[Docs](https://platform.claude.com/docs/en/agents-and-tools/tool-use/memory-tool)

## If something doesn't run

- `authentication_error`: the key isn't exported in this shell, or it was pasted wrong. Export it again.
- `check.py` says your SDK is too old: `pip install -U anthropic`.
- Rate limited on shared Wi-Fi: wait ten seconds and run it again.
- `06_memory.py` wipes and recreates `./sutro_memories/` on every run. That's on purpose.

## Where to go next

Everything here sits on the same API. The features below are worth twenty minutes each, and the
[tool use docs](https://platform.claude.com/docs/en/agents-and-tools/tool-use/overview) are the place to start:

- Search results as content blocks, with citations back
- Structured outputs
- Agent Skills in the API
- MCP connector
- Prompt caching
- Message Batches
- Claude Agent SDK
